# Connect Claude Code to Claude for Government
Source: https://claude.com/docs/government/deploy-claude-code/configure

Connect the Claude Code command-line tool to Claude for Government with managed settings on macOS, Windows, and Linux, and confirm a device is set up.

> **Who this is for:** IT administrators who install the Claude Code command-line tool on agency devices and connect it to Claude for Government.

Claude Code is in early access in Claude for Government. To request access for your agency, contact your Anthropic representative.

Each device needs managed settings that send users to your agency's Claude for Government sign-in. The organization's own Claude Code settings are configured separately, on the [Config](/docs/government/config/settings) page.

> [!NOTE]
>
> Claude Code in Claude Desktop's **Code** tab signs in through Claude Desktop and is turned on by the [**Code in Claude Desktop**](/docs/government/config/settings#code-in-claude-desktop) switch, not the **Claude Code** switch; see [Connect Claude Desktop to Claude for Government](/docs/government/deploy-desktop/configure). The `env` block of these managed settings still applies to Code tab sessions. For the other settings that govern those sessions on a device that also has these managed settings, see [Code in Claude Desktop](/docs/government/security/security-and-data-handling#code-in-claude-desktop).

## Before you begin

* **Claude Code is turned on for the organization.** A tenant administrator or organization owner turns on the **Claude Code** switch under [Product availability](/docs/government/config/settings#product-availability) on the **Config** page. It is off by default, and while it is off, Claude Code exits right after the user signs in.
* **User accounts exist.** Claude Code signs users in to the same accounts as this portal. Each user needs a [routing rule](/docs/government/tenant-admin/identity-and-access) that covers them and a [seat tier](/docs/government/org-admin/seat-tiers) with at least one model enabled.
* **Claude Code is current.** This setup requires Claude Code 2.1.336 or later. To check the installed version, run `claude --version` in a terminal.
* **Devices can reach Claude for Government.** Claude Code must reach the gateway address over HTTPS on port 443, and the user's browser must reach the same sign-in hosts that [Claude Desktop needs](/docs/government/deploy-desktop/configure#network-access).
* **You can place a system-level file or policy.** The settings are enforced only from a system file, a macOS configuration profile, or a machine-level Windows policy. Values for the same keys in a user's own settings cannot override them.
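
The version and network requirements above can be checked from a script. This is a minimal sketch, assuming `claude --version` prints a `major.minor.patch` number and the device connects to the gateway directly; the function names are hypothetical.

```python
import re
import shutil
import socket
import subprocess

MINIMUM_VERSION = (2, 1, 336)


def parse_version(output: str) -> tuple[int, int, int]:
    """Return the first major.minor.patch number found in the text."""
    # Assumption: the output contains a version such as "2.1.336".
    match = re.search(r"(\d+)\.(\d+)\.(\d+)", output)
    if match is None:
        raise ValueError(f"no version number in {output!r}")
    major, minor, patch = (int(part) for part in match.groups())
    return major, minor, patch


def claude_is_current() -> bool:
    """Hypothetical helper: True if the installed tool meets the minimum."""
    executable = shutil.which("claude")
    if executable is None:
        return False
    result = subprocess.run(
        [executable, "--version"], capture_output=True, text=True, check=True
    )
    return parse_version(result.stdout) >= MINIMUM_VERSION


def can_reach(host: str, port: int = 443, timeout: float = 5.0) -> bool:
    """Hypothetical helper: True if a direct TCP connection opens."""
    # Assumption: no web proxy; this call does not use proxy settings.
    try:
        with socket.create_connection((host, port), timeout=timeout):
            return True
    except OSError:
        return False
```

The version is compared as a tuple of numbers because a string comparison would rank `2.1.40` above `2.1.336`. An open TCP connection shows only that the route exists, not that the certificate is trusted.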

## The managed settings

For Claude for Government, Claude Code's [managed settings](https://code.claude.com/docs/en/managed-settings) contain these keys, shown as a `managed-settings.json` file:

```json
{
  "forceLoginMethod": "gateway",
  "forceLoginGatewayUrl": "https://<claude-for-government-host>/gateway-api",
  "env": {
    "CLAUDE_CODE_DISABLE_NONESSENTIAL_TRAFFIC": "1",
    "DISABLE_TELEMETRY": "1",
    "DISABLE_ERROR_REPORTING": "1",
    "CLAUDE_CODE_DISABLE_OFFICIAL_MARKETPLACE_AUTOINSTALL": "1",
    "ANTHROPIC_CUSTOM_HEADERS": "",
    "CLAUDE_CODE_EXTRA_BODY": "",
    "CLAUDE_CODE_EXTRA_METADATA": "",
    "NODE_TLS_REJECT_UNAUTHORIZED": "1",
    "NODE_EXTRA_CA_CERTS": ""
  },
  "parentSettingsBehavior": "merge"
}
```

* **`forceLoginMethod`** (required): replaces Claude Code's sign-in choices with a single **Cloud gateway** screen.
* **`forceLoginGatewayUrl`** (required): the Claude for Government gateway address that the **Cloud gateway** screen connects to. If your agency reaches Claude for Government on a hostname of its own, ask your Anthropic representative which address to use. Otherwise, replace `<claude-for-government-host>` with the domain name you use to access Claude for Government, which is the host in your Claude Desktop [`bootstrapUrl`](/docs/government/deploy-desktop/configure#the-managed-setting). The address contains no credentials.
* **`env`** (required): holds the variables that [Before sign-in](#before-sign-in) describes.
* **`parentSettingsBehavior`** (devices that also run Claude Desktop): where these managed settings govern Claude Desktop's sessions, `"merge"` layers the policy that Claude Desktop supplies (including Code's sandbox) under these settings. Without it, Claude Code [can ignore that policy](/docs/third-party/claude-desktop/code#interaction-with-claude-code%E2%80%99s-own-managed-settings).
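
One way to avoid typing errors is to generate the file from your `bootstrapUrl`. This is a minimal sketch, assuming your agency does not use a hostname of its own; the function names and the `claude-gov.example` address are hypothetical.

```python
import json
from urllib.parse import urlsplit


def gateway_url(bootstrap_url: str) -> str:
    """Build the gateway address from the host in bootstrapUrl."""
    # Assumption: the agency does not use a hostname of its own.
    host = urlsplit(bootstrap_url).hostname
    if not host:
        raise ValueError("bootstrapUrl has no host")
    return f"https://{host}/gateway-api"


def managed_settings(bootstrap_url: str, ca_bundle: str = "",
                     runs_claude_desktop: bool = True) -> dict:
    """Hypothetical helper: return the keys shown in the sample file."""
    settings = {
        "forceLoginMethod": "gateway",
        "forceLoginGatewayUrl": gateway_url(bootstrap_url),
        "env": {
            "CLAUDE_CODE_DISABLE_NONESSENTIAL_TRAFFIC": "1",
            "DISABLE_TELEMETRY": "1",
            "DISABLE_ERROR_REPORTING": "1",
            "CLAUDE_CODE_DISABLE_OFFICIAL_MARKETPLACE_AUTOINSTALL": "1",
            "ANTHROPIC_CUSTOM_HEADERS": "",
            "CLAUDE_CODE_EXTRA_BODY": "",
            "CLAUDE_CODE_EXTRA_METADATA": "",
            "NODE_TLS_REJECT_UNAUTHORIZED": "1",
            "NODE_EXTRA_CA_CERTS": ca_bundle,
        },
    }
    # This key is for devices that also run Claude Desktop.
    if runs_claude_desktop:
        settings["parentSettingsBehavior"] = "merge"
    return settings


# Hypothetical bootstrapUrl; substitute your own.
print(json.dumps(managed_settings("https://claude-gov.example/path"), indent=2))
```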

### Before sign-in

Your organization's settings reach Claude Code only after a user has signed in. From the first launch, `CLAUDE_CODE_DISABLE_NONESSENTIAL_TRAFFIC`, `DISABLE_TELEMETRY`, `DISABLE_ERROR_REPORTING`, and `CLAUDE_CODE_DISABLE_OFFICIAL_MARKETPLACE_AUTOINSTALL` together turn off Claude Code's release-notes download, update checks, automatic setup of the official plugin marketplace, and usage telemetry and error reporting to Anthropic. These features stay off after sign-in.

Every variable in the sample is required. `ANTHROPIC_CUSTOM_HEADERS`, `CLAUDE_CODE_EXTRA_BODY`, and `CLAUDE_CODE_EXTRA_METADATA` must be empty strings so that a user's or a repository's settings file can't change them. `NODE_TLS_REJECT_UNAUTHORIZED` must be `"1"`, which keeps certificate checking on. If your devices need your agency's certificate authority bundle, as [TLS inspection can require](https://code.claude.com/docs/en/network-config#ca-certificate-store), set `NODE_EXTRA_CA_CERTS` to its path; otherwise, leave it empty.
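
These rules can be checked before you deploy. This is a minimal sketch that compares an `env` block with the sample; `env_problems` is a hypothetical name.

```python
# The values shown in the sample.
REQUIRED_VALUES = {
    "CLAUDE_CODE_DISABLE_NONESSENTIAL_TRAFFIC": "1",
    "DISABLE_TELEMETRY": "1",
    "DISABLE_ERROR_REPORTING": "1",
    "CLAUDE_CODE_DISABLE_OFFICIAL_MARKETPLACE_AUTOINSTALL": "1",
    "ANTHROPIC_CUSTOM_HEADERS": "",
    "CLAUDE_CODE_EXTRA_BODY": "",
    "CLAUDE_CODE_EXTRA_METADATA": "",
    "NODE_TLS_REJECT_UNAUTHORIZED": "1",
}


def env_problems(env: dict) -> list[str]:
    """Hypothetical helper: list where an env block departs from the sample."""
    problems = []
    for name, expected in REQUIRED_VALUES.items():
        if name not in env:
            problems.append(f"{name} is missing")
        elif env[name] != expected:
            problems.append(f"{name} differs from the sample value {expected!r}")
    # This variable must be present, but its value depends on the agency.
    if not isinstance(env.get("NODE_EXTRA_CA_CERTS"), str):
        problems.append("NODE_EXTRA_CA_CERTS must be a path or an empty string")
    return problems


print(env_problems({**REQUIRED_VALUES, "NODE_EXTRA_CA_CERTS": ""}))  # prints []
```

A missing variable and an empty one are treated differently on purpose: every variable in the sample is required, and the ones that must be empty strings are set that way so a user's or a repository's settings file can't change them.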

For Claude Code's other environment variables, see [Environment variables](https://code.claude.com/docs/en/env-vars) in the Claude Code documentation.

### Web proxy settings

If your devices use a web proxy that you manage, add `HTTPS_PROXY` and `HTTP_PROXY` (the proxy's address, for example `http://proxy.example.corp:8080`) and `NO_PROXY` (your bypass list, which must keep `localhost`, `127.0.0.1`, and `::1`) to the same `env` block, each under both its uppercase and lowercase name. Claude Code then uses that proxy wherever the device connects from, in place of any other proxy setting on the device.

If your devices connect directly, leave these variables out rather than setting them to empty strings, because an empty value turns off a proxy that a user would otherwise use.
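
The proxy rules can be sketched as follows, assuming `NO_PROXY` takes a comma-separated list; `add_proxy` and the `intranet.example.corp` host are hypothetical.

```python
import json

LOOPBACK = ("localhost", "127.0.0.1", "::1")


def add_proxy(env: dict, proxy_url: str = "", bypass: tuple = ()) -> dict:
    """Hypothetical helper: return a copy of env with the proxy variables."""
    merged = dict(env)
    # Direct connections: leave the variables out instead of emptying them.
    if not proxy_url:
        return merged
    # Keep the loopback names first and drop duplicate entries.
    hosts = dict.fromkeys([*LOOPBACK, *bypass])
    values = {
        "HTTPS_PROXY": proxy_url,
        "HTTP_PROXY": proxy_url,
        # Assumption: the bypass list is comma-separated.
        "NO_PROXY": ",".join(hosts),
    }
    for name, value in values.items():
        merged[name] = value
        merged[name.lower()] = value
    return merged


# Hypothetical bypass host; substitute your own list.
proxy_env = add_proxy({}, "http://proxy.example.corp:8080", ("intranet.example.corp",))
print(json.dumps(proxy_env, indent=2))
```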

## Deploy the settings

Deliver the settings through your device management system wherever you can. Deliver them before users start Claude Code for the first time, so that their first launch opens the **Cloud gateway** screen. Use only one settings location on each device.

Claude Desktop runs Chat, Cowork, and Code through its own copy of Claude Code, which reads these settings, including [proxy values](/docs/third-party/claude-desktop/network-proxy#interaction-with-claude-code-managed-settings) and any [`requiredMaximumVersion`](/docs/government/deploy-desktop/configure#claude-code-maximum-version). For how they combine with your organization's settings, see [Code in Claude Desktop](/docs/government/security/security-and-data-handling#code-in-claude-desktop).

### macOS

Place the managed settings file at `/Library/Application Support/ClaudeCode/managed-settings.json`, or deploy a configuration profile that sets the same top-level keys in the `com.anthropic.claudecode` managed preferences domain, with `env` as a dictionary of strings.
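
For the configuration profile route, the JSON keys can be converted to a property list. This is a minimal sketch, assuming your device management system accepts a property list of keys for a preferences domain and wraps it in a profile; the output is not a complete profile, and `to_plist` is a hypothetical name.

```python
import json
import plistlib

DOMAIN = "com.anthropic.claudecode"


def to_plist(settings_json: str) -> bytes:
    """Hypothetical helper: convert managed-settings.json text to an XML plist."""
    settings = json.loads(settings_json)
    # The profile needs env as a dictionary of strings.
    not_strings = [
        name for name, value in settings.get("env", {}).items()
        if not isinstance(value, str)
    ]
    if not_strings:
        raise ValueError(f"env values must be strings: {not_strings}")
    # Assumption: the management system wraps these keys in a profile for DOMAIN.
    return plistlib.dumps(settings)


# Shortened input for illustration; pass the whole managed settings file.
sample = '{"forceLoginMethod": "gateway", "env": {"DISABLE_TELEMETRY": "1"}}'
print(to_plist(sample).decode("utf-8"))
```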

### Windows

Place the managed settings file at `C:\Program Files\ClaudeCode\managed-settings.json`, or deliver it as machine policy: a `REG_SZ` value named `Settings` under `HKLM\SOFTWARE\Policies\ClaudeCode` that holds the whole JSON document, as in this `.reg` file:

```text
Windows Registry Editor Version 5.00

[HKEY_LOCAL_MACHINE\SOFTWARE\Policies\ClaudeCode]
; substitute your gateway address from "The managed settings"
"Settings"="{\"forceLoginMethod\":\"gateway\",\"forceLoginGatewayUrl\":\"https://<claude-for-government-host>/gateway-api\",\"env\":{\"CLAUDE_CODE_DISABLE_NONESSENTIAL_TRAFFIC\":\"1\",\"DISABLE_TELEMETRY\":\"1\",\"DISABLE_ERROR_REPORTING\":\"1\",\"CLAUDE_CODE_DISABLE_OFFICIAL_MARKETPLACE_AUTOINSTALL\":\"1\",\"ANTHROPIC_CUSTOM_HEADERS\":\"\",\"CLAUDE_CODE_EXTRA_BODY\":\"\",\"CLAUDE_CODE_EXTRA_METADATA\":\"\",\"NODE_TLS_REJECT_UNAUTHORIZED\":\"1\",\"NODE_EXTRA_CA_CERTS\":\"\"},\"parentSettingsBehavior\":\"merge\"}"
```

A value under `HKEY_CURRENT_USER` does not turn on gateway sign-in.
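
Escaping the JSON document by hand is error-prone, so you may prefer to generate the `.reg` text. This is a minimal sketch; `reg_file` and the certificate bundle path are hypothetical.

```python
import json


def reg_file(settings: dict) -> str:
    """Hypothetical helper: return .reg text that sets the machine policy."""
    # One line of compact JSON, since the value is a single string.
    document = json.dumps(settings, separators=(",", ":"))
    # Escape backslashes before quotes, or the quote escapes get doubled.
    escaped = document.replace("\\", "\\\\").replace('"', '\\"')
    return "\r\n".join([
        "Windows Registry Editor Version 5.00",
        "",
        r"[HKEY_LOCAL_MACHINE\SOFTWARE\Policies\ClaudeCode]",
        f'"Settings"="{escaped}"',
        "",
    ])


# Shortened input with a hypothetical path; pass the whole settings document.
print(reg_file({"env": {"NODE_EXTRA_CA_CERTS": r"C:\Agency\ca.pem"}}))
```

A backslash in a Windows path is escaped twice, once for JSON and once for the `.reg` format, so it appears as four backslashes in the file.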

### Linux and Windows Subsystem for Linux

On Linux, place the managed settings file at `/etc/claude-code/managed-settings.json` (root required).

Claude Code inside Windows Subsystem for Linux (WSL) reads that same path inside each distribution. To manage the settings from Windows instead, add `"wslInheritsWindowsSettings": true` to the machine-level Windows policy or file alongside the other keys. Claude Code inside WSL then reads the Windows settings first and needs no file inside the distribution.
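
Both options can be sketched as follows. The function names are hypothetical, and the file permissions (writable by root, readable by all users) are an assumption.

```python
import json
from pathlib import Path

LINUX_PATH = Path("/etc/claude-code/managed-settings.json")


def install_on_linux(settings: dict, path: Path = LINUX_PATH) -> None:
    """Hypothetical helper: write the file; run as root for the default path."""
    path.parent.mkdir(parents=True, exist_ok=True)
    path.write_text(json.dumps(settings, indent=2) + "\n", encoding="utf-8")
    # Assumption: users need to read the file but must not change it.
    path.parent.chmod(0o755)
    path.chmod(0o644)


def for_windows_and_wsl(settings: dict) -> dict:
    """Hypothetical helper: return Windows settings that WSL also reads."""
    # The value is a JSON boolean, not a string.
    return {**settings, "wslInheritsWindowsSettings": True}


# Shortened input for illustration; pass the whole settings document.
print(json.dumps(for_windows_and_wsl({"forceLoginMethod": "gateway"})))
```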

## Sign in

Before a user's first gateway sign-in, have them remove any earlier claude.ai sign-in with `claude auth logout` in a terminal or with VS Code's **Claude Code: Logout** command. Signing out later also removes the gateway sign-in.

VS Code extension users who sign in through the gateway in a terminal need the standalone command-line tool. The copy of Claude Code that the extension runs follows these managed settings and must also meet the [minimum version](#before-you-begin). The copy bundled with the extension has the same version number as the extension, which VS Code's **Extensions** view shows.

With the settings in place, a first sign-in goes as follows. A user who has already used Claude Code on the device starts the same sign-in by running `/login` at the Claude Code prompt.

**1. Start Claude Code**

The user runs `claude` in a terminal. The **Cloud gateway** screen shows the gateway address, and the user presses **Enter** to connect.

**2. Confirm the gateway certificate**

The first time each user connects from a device, Claude Code shows the first 16 characters of the gateway's TLS certificate fingerprint (SHA-256) and asks them to trust it. Your Anthropic representative provides the expected fingerprint. Publish it to your users with the rollout, and again when the certificate is renewed; they compare it ignoring colons and letter case.

If your network inspects TLS connections to the gateway, users behind the inspection see the fingerprint of the certificate that the inspection presents for the gateway's host. Get that fingerprint from the team that runs the inspection and publish it too. Each time the certificate a device sees changes, its user confirms the new fingerprint and signs in again.

**3. Finish sign-in in the browser**

Claude Code opens the Claude for Government sign-in page in the default browser and shows a one-time code in the terminal. The user signs in with your identity provider, checks that the code on the page matches the terminal, and approves.

**4. Return to the terminal**

If the terminal shows **Signed in to Cloud gateway as** followed by the user's email address, the user confirms with **Yes, continue**. The terminal then shows **Connected to Cloud gateway**, and Claude Code downloads the organization's settings and restarts to apply them. If those settings include items that Claude Code asks users to approve, such as a [Telemetry endpoint](/docs/government/config/settings#telemetry-endpoint), it shows a **Managed settings require approval** prompt the first time and whenever those settings change; choosing **No** exits Claude Code. Unattended runs such as `claude -p` apply the settings without prompting.
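
The fingerprint comparison in step 2 can be sketched as follows, assuming the device connects directly. The function names and fingerprint values are hypothetical.

```python
import hashlib
import socket
import ssl


def normalize(fingerprint: str) -> str:
    """Drop colons and letter case, as users do when they compare."""
    return fingerprint.replace(":", "").strip().lower()


def matches(shown: str, published: str) -> bool:
    """Hypothetical helper: True if the shown prefix starts the published value."""
    prefix = normalize(shown)
    return bool(prefix) and normalize(published).startswith(prefix)


def presented_fingerprint(host: str, port: int = 443) -> str:
    """Hypothetical helper: hash the certificate this device receives."""
    context = ssl.create_default_context()
    # Assumption: no web proxy; this connects to the host directly.
    with socket.create_connection((host, port), timeout=10) as raw:
        with context.wrap_socket(raw, server_hostname=host) as tls:
            certificate = tls.getpeercert(binary_form=True)
    return hashlib.sha256(certificate).hexdigest()


# Hypothetical, shortened values.
print(matches("0123456789abcdef", "01:23:45:67:89:AB:CD:EF:00:11"))  # prints True
```

Use `presented_fingerprint` only to see what a device receives. The value you publish still comes from your Anthropic representative or the team that runs the inspection.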

A sign-in lasts until the organization's [Session idle timeout](/docs/government/config/settings#session-idle-timeout) or [Maximum session length](/docs/government/config/settings#maximum-session-length) is reached, and at most 30 days. It also ends when the user's account is deactivated or an administrator signs the user out. If a user signs in to Claude Code again while six of their sign-ins are active, the one closest to expiring ends (see [Sessions](/docs/government/account/sessions#how-long-sessions-last)). When a sign-in ends, Claude Code asks the user to sign in again, which they do with `/login` at the Claude Code prompt.
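
As a rough model of these time and count limits, assume the idle timeout counts from the last activity and the other two limits count from the sign-in. The function names, dates, and durations in this sketch are hypothetical.

```python
from datetime import datetime, timedelta

HARD_LIMIT = timedelta(days=30)
MAX_ACTIVE = 6


def sign_in_ends(signed_in: datetime, last_activity: datetime,
                 idle_timeout: timedelta, max_length: timedelta) -> datetime:
    """Hypothetical model: the earliest of the three time limits wins."""
    return min(
        last_activity + idle_timeout,  # assumption: counts from last activity
        signed_in + max_length,        # assumption: counts from sign-in
        signed_in + HARD_LIMIT,
    )


def add_sign_in(expiries: list[datetime], new_expiry: datetime) -> list[datetime]:
    """Hypothetical model: at the limit, drop the sign-in closest to expiring."""
    active = sorted(expiries)
    if len(active) >= MAX_ACTIVE:
        active = active[1:]
    return [*active, new_expiry]


# Hypothetical values: an 8-hour idle timeout and a 7-day maximum length.
end = sign_in_ends(datetime(2025, 1, 1, 9), datetime(2025, 1, 3, 17),
                   timedelta(hours=8), timedelta(days=7))
print(end)  # prints 2025-01-04 01:00:00
```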

## Confirm it worked

Before the wider rollout, use an administrator account to place the managed settings on one device, at the [location for the operating system](#deploy-the-settings). Then run these checks as an ordinary user.

**1. Check the sign-in screen**

Start `claude` in a terminal as a user who has not signed in. If that user has used Claude Code on the device before, run `/login` at the Claude Code prompt. The only sign-in option should be the **Cloud gateway** screen showing your gateway address.

**2. Check that the env block arrived**

Before signing in, run `claude doctor` in a terminal. With the standard installer or an npm install, it reports auto-updates as disabled by `CLAUDE_CODE_DISABLE_NONESSENTIAL_TRAFFIC`, which shows that the `env` block reached Claude Code. (Homebrew, WinGet, and Linux package installs report updates as managed by the package manager instead.)

**3. Check the setting sources**

After sign-in, run `/status` inside Claude Code. **API provider** reads **Cloud gateway**, **Gateway URL** shows your gateway address, and **Setting sources** lists **Enterprise managed settings (remote)**.

**4. Check that organization settings arrived**

Change one visible setting under [Claude Code](/docs/government/config/settings#claude-code) on the **Config** page for a test organization, start a new Claude Code session as a member of it, and confirm the change took effect.
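
Alongside these checks, a script can confirm that an ordinary user can read the deployed file and that its top-level keys are set. This is a minimal sketch, assuming you deployed a file rather than a configuration profile or registry value; `file_problems` is a hypothetical name.

```python
import json
import platform
from pathlib import Path

# Assumption: the settings were deployed as a file.
PATHS = {
    "Darwin": "/Library/Application Support/ClaudeCode/managed-settings.json",
    "Windows": r"C:\Program Files\ClaudeCode\managed-settings.json",
    "Linux": "/etc/claude-code/managed-settings.json",
}


def file_problems(path: Path) -> list[str]:
    """Hypothetical helper: list problems with a deployed settings file."""
    try:
        settings = json.loads(path.read_text(encoding="utf-8"))
    except OSError as error:
        return [f"cannot read the file: {error}"]
    except ValueError as error:
        return [f"not valid JSON: {error}"]
    if not isinstance(settings, dict):
        return ["the file must hold a JSON object"]
    problems = []
    if settings.get("forceLoginMethod") != "gateway":
        problems.append("forceLoginMethod is not 'gateway'")
    url = settings.get("forceLoginGatewayUrl")
    # A "<" means the placeholder host from the sample is still in place.
    if not isinstance(url, str) or not url.startswith("https://") or "<" in url:
        problems.append("forceLoginGatewayUrl is not a gateway address")
    if not isinstance(settings.get("env"), dict):
        problems.append("the env block is missing")
    return problems


print(file_problems(Path(PATHS[platform.system()])))
```

An empty list means only that the file is in place and well formed. The checks inside Claude Code are what show that it applied the settings.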

## Troubleshooting

| What you see | Likely cause | What to do |
| - | - | - |
| Claude Code offers claude.ai and Claude Console sign-in instead of the **Cloud gateway** screen | The managed settings did not reach Claude Code: wrong path, a Windows value under `HKEY_CURRENT_USER` or with another name, a misspelled key, or Claude Code was already running | Check the [location for the operating system](#deploy-the-settings), then exit and restart Claude Code |
| The **Cloud gateway** screen says `Gateway login is required by your organization's policy` | `forceLoginGatewayUrl` is missing or empty | Add the gateway address to the same managed settings and restart Claude Code |
| At sign-in, Claude Code shows `Login Error: Hostname/IP does not match certificate's altnames` | The proxy's address starts with `https://` and Claude Code is older than 2.1.307 | Update Claude Code, then have the user sign in again |
| Sign-in ends with `Could not verify the gateway's TLS certificate` | Claude Code doesn't trust the certificate's issuer, such as the certificate authority your TLS inspection uses | Add the issuer's root certificate to the device's [certificate store](https://code.claude.com/docs/en/network-config#ca-certificate-store), or to a bundle that [`NODE_EXTRA_CA_CERTS`](#before-sign-in) names in these managed settings (not in the place the message suggests), then restart Claude Code |
| Claude Code reports `Could not resolve gateway host`, or another connection error for the address shown | The address in `forceLoginGatewayUrl` is not the [gateway address](#the-managed-settings), or the device cannot reach it | Correct the address, or restore the device's route to the gateway over HTTPS on port 443, then restart Claude Code |
| `Unable to connect to Anthropic services` at first start, before any sign-in screen | `forceLoginMethod` and `forceLoginGatewayUrl` did not reach Claude Code from a system-level location | Check the [location for the operating system](#deploy-the-settings), then start Claude Code again |
| `claude doctor`, run before sign-in on the standard installer or an npm install, reports auto-updates as enabled | The `env` block did not reach Claude Code | Compare the deployed settings with the [sample managed settings](#the-managed-settings), then restart Claude Code |
| When it starts or right after sign-in, Claude Code exits with `Cloud gateway <address> refused managed settings for this account (403): Claude Code may not be enabled for your organization` | The **Claude Code** switch is off at a level that applies to the user (tenant, organization, or directory group) | Turn on the **Claude Code** switch under [Product availability](/docs/government/config/settings#product-availability) at that level (at the tenant level, **Reset to default** instead lets each organization's own switch decide), then have the user start Claude Code again. [**Compare config across levels**](/docs/government/config/overview#comparing-settings-across-levels) on the **Config** page shows which level turns it off |
| When it starts or right after sign-in, Claude Code exits with `Couldn't load settings from Cloud gateway <address>` | Claude Code could not reach the gateway, or could not apply the settings it sent (the rest of the message says which) | If the message says to check the network connection, confirm the device reaches the gateway over HTTPS on port 443, then have the user start Claude Code again. Otherwise, or if it persists, contact your Anthropic representative |
| In a session that was working, every request fails with a 403 error that says `Claude Code is not turned on for your organization` | The **Claude Code** switch was turned off while Claude Code was running | Turn the switch back on at the level that turned it off; the next request then succeeds |
| Before the user has signed in, Claude Code exits with `Administrator policy requires a Cloud gateway sign-in on this machine` | A credential from earlier use is present: `ANTHROPIC_API_KEY` or `ANTHROPIC_AUTH_TOKEN` in the environment, an `apiKeyHelper` in the user's settings, or a saved Claude Console key | Remove the variable or the `apiKeyHelper` entry, or have the user run `claude auth logout` in a terminal, then start `claude` and sign in |
| Claude Code says `TLS certificate changed since you connected` and asks the user to run `/login` | The gateway certificate was renewed, or your TLS inspection presents a different one | Confirm the new fingerprint with your Anthropic representative, or with the team that runs the inspection, send it to users, and have them run `/login` at the Claude Code prompt, accept it, and sign in again |
| Sign-in ends with `The gateway's TLS certificate changed during sign-in` | Your TLS inspection presented a different certificate later in the same sign-in | Have every inspecting appliance present the same certificate for the gateway's host on every connection, then have the user sign in again |
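
For the `Administrator policy requires a Cloud gateway sign-in on this machine` row, a script can look for two of the three causes. This is a minimal sketch, assuming the user's settings are at `~/.claude/settings.json`; it cannot see a saved Claude Console key, and `leftover_credentials` is a hypothetical name.

```python
import json
import os
from pathlib import Path

CREDENTIAL_VARIABLES = ("ANTHROPIC_API_KEY", "ANTHROPIC_AUTH_TOKEN")
# Assumption: the location of the user's settings file.
USER_SETTINGS = Path.home() / ".claude" / "settings.json"


def leftover_credentials(environ, settings_path: Path) -> list[str]:
    """Hypothetical helper: name the leftover credentials, never their values."""
    found = [name for name in CREDENTIAL_VARIABLES if environ.get(name)]
    try:
        settings = json.loads(settings_path.read_text(encoding="utf-8"))
    except (OSError, ValueError):
        # A missing or unreadable file is treated as having no entry.
        settings = {}
    if isinstance(settings, dict) and "apiKeyHelper" in settings:
        found.append("apiKeyHelper")
    return found


print(leftover_credentials(os.environ, USER_SETTINGS))
```

Run it as the affected user, from the same terminal that starts `claude`, so that it sees the same environment.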

## Things to know

* Only a gateway sign-in delivers the organization's settings to the Claude Code command-line tool, which fetches them before each start and hourly while it runs. After a user signs in, the organization's settings replace the Claude Code policy in these managed settings, including hooks and permission rules. From these managed settings, Claude Code still reads the sign-in keys (`forceLoginMethod` and `forceLoginGatewayUrl`), any `env` variables the organization's settings leave unset, and the [keys Claude Code reads from every admin source](https://code.claude.com/docs/en/managed-settings#keys-read-from-every-admin-source).
* A cloud provider such as Amazon Bedrock, selected earlier in a user's environment or Claude Code settings, still applies whenever Claude Code has no gateway sign-in for the user, for example before the first sign-in or after one expires. Claude Code then uses that provider instead of requiring the gateway sign-in. Remove that provider selection from devices you set up for Claude for Government.
* After sign-in, the organization's settings turn off these six Claude Code settings wherever they are set: `apiKeyHelper`, `proxyAuthHelper`, `awsAuthRefresh`, `awsCredentialExport`, `gcpAuthRefresh`, and `otelHeadersHelper`. If your proxy needs `proxyAuthHelper`, raise it with your Anthropic representative before you deploy.
* To take a device out of this setup, have its users sign out with `claude auth logout` in a terminal, then remove the managed settings.
* With Claude for Government, the command-line tool has no access to Claude Code features that [require a claude.ai account](https://code.claude.com/docs/en/feature-availability#features-that-require-a-claude-subscription), such as cloud sessions, Remote Control, and cloud scheduled tasks. [Fast mode](https://code.claude.com/docs/en/fast-mode) isn't available either.
* Because these settings turn off background updates, distribute new versions through your software deployment tooling, or have users update with `claude update` in a terminal (standard installer) or with their package manager.
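
The way the two sources combine after sign-in can be modeled as follows. This is a simplified sketch of the rules in the list above, not Claude Code's implementation: it leaves out the keys read from every admin source, and `effective_policy`, `AGENCY_FLAG`, and the sample values are hypothetical.

```python
SIGN_IN_KEYS = ("forceLoginMethod", "forceLoginGatewayUrl")
TURNED_OFF = (
    "apiKeyHelper", "proxyAuthHelper", "awsAuthRefresh",
    "awsCredentialExport", "gcpAuthRefresh", "otelHeadersHelper",
)


def effective_policy(managed: dict, organization: dict) -> dict:
    """Hypothetical model of the admin policy after a gateway sign-in."""
    # The organization's settings replace the device policy, hooks included.
    policy = dict(organization)
    # The sign-in keys still come from the device's managed settings.
    for key in SIGN_IN_KEYS:
        if key in managed:
            policy[key] = managed[key]
    # Device env variables apply only where the organization leaves them unset.
    policy["env"] = {**managed.get("env", {}), **organization.get("env", {})}
    # Assumption: "turned off" is modeled here as removing the key.
    for key in TURNED_OFF:
        policy.pop(key, None)
    return policy


# Hypothetical values.
device = {
    "forceLoginMethod": "gateway",
    "hooks": {},
    "env": {"DISABLE_TELEMETRY": "1", "AGENCY_FLAG": "device"},
}
remote = {"env": {"AGENCY_FLAG": "organization"}}
print(effective_policy(device, remote))
```

In this model the device's `hooks` entry is dropped, `DISABLE_TELEMETRY` survives, and the organization's value for `AGENCY_FLAG` wins.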